# Understanding Authorization in MCP
Source: https://modelcontextprotocol.io/docs/2026-07-28/tutorials/security/authorization

Learn how to implement secure authorization for MCP servers using OAuth 2.1 to protect sensitive resources and operations

Authorization in the Model Context Protocol (MCP) secures access to sensitive resources and operations exposed by MCP servers. If your MCP server handles user data or administrative actions, authorization lets only permitted users reach its endpoints.

MCP authorization follows [OAuth 2.1](https://datatracker.ietf.org/doc/html/draft-ietf-oauth-v2-1-13) and works with any authorization or identity system that meets its requirements. This guide explains the flow, then shows how to protect a small server. The full requirements are in the [Authorization specification](/specification/2026-07-28/basic/authorization).

## When Should You Use Authorization?

Authorization is **optional** for MCP servers. It is strongly recommended when:

* Your server works with user-specific data such as emails, documents, or databases
* You need to audit who performed which actions
* Your server grants access to APIs that require user consent
* You're building for enterprise environments with strict access controls
* You want to rate-limit or track usage per user

> [!TIP]
>
> **Authorization for Local MCP Servers**
>
> The OAuth flow in this guide is for HTTP-based transports. Servers that use the [stdio transport](/specification/2026-07-28/basic/transports/stdio) should retrieve credentials from the environment instead. They run locally, so they can also use credentials from libraries embedded in the server.

## The Authorization Flow: Step by Step

Three parties take part. Your **MCP server** is an OAuth resource server. In this role it validates access tokens and doesn't issue them. The **MCP client** is an OAuth client acting on behalf of a user. The **authorization server** authenticates the user and issues tokens for your MCP server. It can be a separate service or be hosted together with the MCP server.

```mermaid theme={null}
sequenceDiagram
    participant B as Browser
    participant C as MCP Client
    participant M as MCP Server
    participant A as Authorization Server

    C->>M: MCP request without a token
    M-->>C: 401 with WWW-Authenticate
    C->>M: GET Protected Resource Metadata
    M-->>C: authorization_servers, scopes_supported
    C->>A: GET authorization server metadata
    A-->>C: Endpoints and capabilities
    Note over C,A: Client identifies itself:<br/>pre-registered ID or metadata document
    Note over C: Record the issuer
    C->>B: Open authorization URL<br/>(PKCE challenge, resource, scope)
    B->>A: User logs in and consents
    A-->>B: Redirect with code and iss
    B->>C: Authorization code
    Note over C: Validate iss
    C->>A: Code, PKCE verifier, resource
    A-->>C: Access token for this MCP server
    C->>M: MCP request with the token
    M-->>C: MCP response
```

**1. Initial Request**

When a client sends a request without a valid token, your server responds with `401 Unauthorized`. The `WWW-Authenticate` header can point to the [Protected Resource Metadata (PRM)](https://datatracker.ietf.org/doc/html/rfc9728) document. It should also name the scopes needed to access the resource.

```http theme={null}
HTTP/1.1 401 Unauthorized
WWW-Authenticate: Bearer resource_metadata="https://your-server.com/.well-known/oauth-protected-resource/mcp",
                         scope="mcp:tools"
```

The client should request the scopes named in the challenge. If the challenge names none, it should request everything in the PRM document's `scopes_supported`. If that is missing too, it should leave out the `scope` parameter. See [Scope Selection Strategy](/specification/2026-07-28/basic/authorization#scope-selection-strategy).

A server must include the `resource_metadata` pointer or serve the PRM document at a well-known URI. It can do both. When the pointer is missing, the client first tries `/.well-known/oauth-protected-resource` followed by the path of the MCP endpoint. It then tries the same URL without the path. See [Protected Resource Metadata Discovery Requirements](/specification/2026-07-28/basic/authorization/authorization-server-discovery#protected-resource-metadata-discovery-requirements).

**2. Protected Resource Metadata Discovery**

The client fetches the PRM document to learn which authorization servers the MCP server trusts. `authorization_servers` must contain at least one entry.

```json theme={null}
{
  "resource": "https://your-server.com/mcp",
  "authorization_servers": ["https://auth.your-server.com"],
  "scopes_supported": ["mcp:tools"]
}
```

`resource` identifies your MCP server. Use the exact URL that clients connect to. [RFC 9728 Section 3.3](https://datatracker.ietf.org/doc/html/rfc9728#section-3.3) says clients must not use a document whose `resource` doesn't match.
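A client might apply the two rules of this step as follows. The name `trusted_authorization_servers` is hypothetical, and the sketch assumes the expected resource is the exact URL the client connects to.

```python
def trusted_authorization_servers(prm: dict, mcp_url: str) -> list[str]:
    """Hypothetical helper: check a parsed PRM document and return its servers."""
    # Assumption: the expected resource is the URL the client connects to.
    # The comparison is exact, so a trailing slash counts as a mismatch.
    if prm.get("resource") != mcp_url:
        raise ValueError("PRM resource does not match this MCP server")

    servers = prm.get("authorization_servers")
    # The list must exist and contain at least one entry
    if not isinstance(servers, list) or not servers:
        raise ValueError("PRM document lists no authorization servers")
    return servers
```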

**3. Authorization Server Discovery**

The client picks an authorization server and fetches its metadata. The metadata can be at an [OAuth 2.0 Authorization Server Metadata](https://datatracker.ietf.org/doc/html/rfc8414) or an [OpenID Connect Discovery](https://openid.net/specs/openid-connect-discovery-1_0.html) URL. Clients must support both and try the URLs in the [order the specification defines](/specification/2026-07-28/basic/authorization/authorization-server-discovery#authorization-server-metadata-discovery).

```json theme={null}
{
  "issuer": "https://auth.your-server.com",
  "authorization_endpoint": "https://auth.your-server.com/authorize",
  "token_endpoint": "https://auth.your-server.com/token",
  "jwks_uri": "https://auth.your-server.com/jwks",
  "response_types_supported": ["code"],
  "grant_types_supported": ["authorization_code", "refresh_token"],
  "token_endpoint_auth_methods_supported": ["none"],
  "code_challenge_methods_supported": ["S256"],
  "client_id_metadata_document_supported": true,
  "authorization_response_iss_parameter_supported": true
}
```

The client must check two of these values:

* `issuer` must be identical to the issuer identifier used to build the metadata URL. If it isn't, the client must not use the document.
* `code_challenge_methods_supported` must be present. If it's absent, the client must refuse to proceed, because the authorization server doesn't support PKCE.
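Both checks can be sketched as one function. The name `check_server_metadata` is hypothetical. The last check is an addition that assumes a client that only implements the `S256` method.

```python
def check_server_metadata(metadata: dict, expected_issuer: str) -> dict:
    """Hypothetical helper: return the metadata only if the client may use it."""
    # expected_issuer is the identifier that was used to build the metadata URL
    if metadata.get("issuer") != expected_issuer:
        raise ValueError("Issuer mismatch, the document must not be used")

    methods = metadata.get("code_challenge_methods_supported")
    if not methods:
        raise ValueError("PKCE support is not advertised, refusing to proceed")

    # Assumption: this client only implements S256
    if "S256" not in methods:
        raise ValueError("The authorization server does not offer S256")
    return metadata
```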

**4. Client Registration**

The client needs a client ID that the authorization server accepts. The options are summarized in [Client Registration Approaches](#client-registration-approaches).

**5. User Authorization**

The client opens a browser at the `authorization_endpoint`. The request includes a [PKCE](https://datatracker.ietf.org/doc/html/draft-ietf-oauth-v2-1-13#section-7.5.2) `code_challenge` and the `resource` parameter ([RFC 8707](https://datatracker.ietf.org/doc/html/rfc8707)), set to the MCP server's URL:

```http theme={null}
GET /authorize?response_type=code
    &client_id=https%3A%2F%2Fapp.example.com%2Foauth%2Fclient-metadata.json
    &redirect_uri=http%3A%2F%2F127.0.0.1%3A8090%2Fcallback
    &scope=mcp%3Atools
    &resource=https%3A%2F%2Fyour-server.com%2Fmcp
    &code_challenge=E9Melhoa2OwvFrEMTJguCHaoeK1t8URWbuGJSstw-cM
    &code_challenge_method=S256
    &state=af0ifjsldkj HTTP/1.1
Host: auth.your-server.com
```

The line breaks in this example are only there to make it easier to read.

After the user logs in and consents, the authorization server redirects back to the client with a `code` and the `state`. If it supports [RFC 9207](https://datatracker.ietf.org/doc/html/rfc9207), it also returns `iss`.

Before it opens the browser, the client must record the `issuer` from the validated metadata. Before it exchanges the code, it must [validate `iss`](/specification/2026-07-28/basic/authorization#authorization-response-validation) against that issuer, without normalizing either value. If the authorization server advertises support for `iss`, the client must reject a response that leaves it out. The same check applies to error responses. If an error response fails the check, the client must not act on the error or display it.

The client should also discard a response whose `state` is missing or different from the value it sent.
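The order of these checks matters, because `iss` has to be validated before the client looks at an error. A minimal sketch follows, with hypothetical function and exception names. It assumes the response parameters arrive in the query string of the redirect URL.

```python
from urllib.parse import parse_qs, urlsplit


class DiscardedResponse(Exception):
    """Hypothetical: the response is untrusted and must not be acted on."""


class AuthorizationFailed(Exception):
    """Hypothetical: a trusted response that reports an error."""


def read_authorization_code(
    redirect_url: str, issuer: str, state: str, iss_advertised: bool
) -> str:
    # Assumption: parameters are in the query string. Blank values are kept,
    # so an empty `iss` counts as a mismatch and not as a missing value.
    query = parse_qs(urlsplit(redirect_url).query, keep_blank_values=True)
    params = {name: values[0] for name, values in query.items()}

    iss = params.get("iss")
    if iss is None:
        if iss_advertised:
            raise DiscardedResponse("iss is missing")
    elif iss != issuer:  # exact comparison of the decoded value, no normalization
        raise DiscardedResponse("iss does not match the recorded issuer")

    if params.get("state") != state:
        raise DiscardedResponse("state is missing or different")

    # The error is only read after the checks above have passed
    if "error" in params:
        raise AuthorizationFailed(params["error"])
    if not params.get("code"):
        raise DiscardedResponse("code is missing")
    return params["code"]
```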

The client then sends the code, the PKCE verifier, and the same `resource` value to the `token_endpoint`. It receives an access token, and the authorization server can choose to return a refresh token too:

```json theme={null}
{
  "access_token": "eyJhbGciOiJSUzI1NiIs...",
  "token_type": "Bearer",
  "expires_in": 3600,
  "scope": "mcp:tools"
}
```
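The request that produces this response is a form-encoded `POST`. The sketch below builds it without sending it. The name `build_token_request` is hypothetical, and it assumes a public client that has no secret.

```python
from urllib.parse import urlencode
from urllib.request import Request


def build_token_request(
    token_endpoint: str,
    code: str,
    verifier: str,
    client_id: str,
    redirect_uri: str,
    resource: str,
) -> Request:
    """Hypothetical helper: build the code exchange request."""
    form = {
        "grant_type": "authorization_code",
        "code": code,
        "code_verifier": verifier,
        # Assumption: a public client, which identifies itself with client_id alone
        "client_id": client_id,
        # Repeated here for servers that follow OAuth 2.0 and expect it
        "redirect_uri": redirect_uri,
        # The same value that was sent in the authorization request
        "resource": resource,
    }
    return Request(
        token_endpoint,
        data=urlencode(form).encode("ascii"),
        headers={"Content-Type": "application/x-www-form-urlencoded"},
        method="POST",
    )
```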

**6. Making Authenticated Requests**

The client sends the access token in the `Authorization` header of **every** HTTP request, and never in the URL:

```http theme={null}
POST /mcp HTTP/1.1
Host: your-server.com
Authorization: Bearer eyJhbGciOiJSUzI1NiIs...
Content-Type: application/json
Accept: application/json, text/event-stream
MCP-Protocol-Version: 2026-07-28
Mcp-Method: tools/list

{
  "jsonrpc": "2.0",
  "id": 1,
  "method": "tools/list",
  "params": {
    "_meta": {
      "io.modelcontextprotocol/protocolVersion": "2026-07-28",
      "io.modelcontextprotocol/clientInfo": {
        "name": "ExampleClient",
        "version": "1.0.0"
      },
      "io.modelcontextprotocol/clientCapabilities": {}
    }
  }
}
```

Before it processes the request, the MCP server validates the token and checks that the token was issued for this server. An invalid or expired token gets a `401`.

If the token is valid but lacks a scope, the server should respond with `403 Forbidden` and an `insufficient_scope` challenge:

```http theme={null}
HTTP/1.1 403 Forbidden
WWW-Authenticate: Bearer error="insufficient_scope",
                         scope="mcp:tools",
                         resource_metadata="https://your-server.com/.well-known/oauth-protected-resource/mcp"
```

The client should then start a [step-up authorization flow](/specification/2026-07-28/basic/authorization#step-up-authorization-flow). It requests the scopes in the challenge together with the scopes it requested before, and it should limit how often it retries.

## Client Registration Approaches

| Approach | When to Use |
| - | - |
| **Pre-registration** | The client already has credentials for this authorization server |
| **Client ID Metadata Documents** | Client and server have no prior relationship (most common) |

A client that supports both should try them in that order. If neither is available, it should ask the user for the credentials of a client registered with the authorization server: the client ID, and the client secret if there is one. See [Client Registration](/specification/2026-07-28/basic/authorization/client-registration).

> [!WARNING]
>
> Dynamic Client Registration (DCR) is [deprecated](/specification/2026-07-28/deprecated) as of protocol version `2026-07-28`. New implementations should use [Client ID Metadata Documents](#client-id-metadata-documents) (CIMD) instead.
>
> Existing clients can [fall back to DCR](/specification/2026-07-28/basic/authorization/client-registration#dynamic-client-registration) before asking the user for a client ID and secret. This is applicable if the authorization server doesn't support CIMD and allows clients to register at runtime through its `registration_endpoint`.
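The full order, including the deprecated fallback, can be sketched as a short decision function. The function name, its parameters, and the returned labels are hypothetical.

```python
def choose_registration(
    metadata: dict,
    preregistered_issuers: set[str],
    hosts_metadata_document: bool,
    allow_dcr: bool = False,
) -> str:
    """Hypothetical helper: pick a registration approach for one authorization server."""
    # 1. Credentials that already exist for this issuer
    if metadata["issuer"] in preregistered_issuers:
        return "pre-registration"

    # 2. CIMD, which needs support on both sides
    server_supports_cimd = metadata.get("client_id_metadata_document_supported") is True
    if server_supports_cimd and hosts_metadata_document:
        return "cimd"

    # 3. Deprecated fallback, off unless an existing client opts in
    if allow_dcr and not server_supports_cimd and metadata.get("registration_endpoint"):
        return "dcr"

    # 4. Nothing automatic is available
    return "ask-user"
```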

### Client ID Metadata Documents

With a [Client ID Metadata Document](https://datatracker.ietf.org/doc/html/draft-ietf-oauth-client-id-metadata-document-00) (CIMD), the client uses an HTTPS URL as its `client_id` and hosts a JSON document there. The authorization server fetches the document and validates it when it receives an authorization request.

```json theme={null}
{
  "client_id": "https://app.example.com/oauth/client-metadata.json",
  "client_name": "Example MCP Client",
  "redirect_uris": ["http://127.0.0.1:8090/callback"],
  "application_type": "native",
  "grant_types": ["authorization_code", "refresh_token"],
  "response_types": ["code"],
  "token_endpoint_auth_method": "none"
}
```

The URL must use `https` and contain a path, such as `/oauth/client-metadata.json`. The document must contain at least `client_id`, `client_name`, and `redirect_uris`, and its `client_id` must match the URL exactly.
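A client author can check a document against these rules before publishing it. This sketch covers only the rules listed here, not everything an authorization server validates. The name `cimd_problems` is hypothetical, and it assumes that a bare `/` doesn't count as a path.

```python
from urllib.parse import urlsplit

REQUIRED_FIELDS = ("client_id", "client_name", "redirect_uris")


def cimd_problems(url: str, document: dict) -> list[str]:
    """Hypothetical helper: list the rules that the URL or the document breaks."""
    problems = []
    parts = urlsplit(url)
    if parts.scheme != "https":
        problems.append("URL must use https")
    # Assumption: "/" on its own is treated as having no path
    if parts.path in ("", "/"):
        problems.append("URL must contain a path")

    problems += [f"missing {name}" for name in REQUIRED_FIELDS if name not in document]

    # The comparison is exact, with no URL normalization
    if "client_id" in document and document["client_id"] != url:
        problems.append("client_id must match the URL exactly")
    return problems
```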

Authorization servers advertise support with `"client_id_metadata_document_supported": true`. A client can use the same client ID with every authorization server that supports CIMD. It doesn't need to register again if your MCP server changes authorization servers.

### Pre-registration

The client ID is set up in advance, along with credentials if they're needed. They can be built into the client or entered by the user.

Credentials belong to the authorization server that issued them. Clients must store them by `issuer` and never use them with a different authorization server. See [Authorization Server Binding](/specification/2026-07-28/basic/authorization/client-registration#authorization-server-binding).

## Choosing an Authorization Server

Use an existing identity provider or authorization server product. Client registration happens between the client and the authorization server, so your MCP server needs no registration code.

Check these points before you choose one:

* **Audience.** Your MCP server must reject tokens that weren't issued for it. The `resource` value from the client should become the token's audience, which is the `aud` claim in a JWT. Some products need a setting for this, or let you configure the audience on a scope instead. Others always use their own identifier. In that case, compare the audience with that identifier, and keep your server's URL as the PRM `resource`. The identifier must belong to this MCP server only, so don't share one application registration between servers.
* **Metadata.** It must serve metadata through RFC 8414 or OpenID Connect Discovery. The metadata must contain `code_challenge_methods_supported`. Look at the real document, because some products support PKCE but leave this value out, and clients that follow the specification then refuse to connect.
* **CIMD.** It should support CIMD, which it advertises with `client_id_metadata_document_supported`. In some products you have to enable this, or list the client domains you accept.
* **Token format.** The examples below need signed JWT access tokens. Otherwise, you need another way to validate tokens, such as a vendor SDK or an introspection endpoint.
* **Public clients.** Many MCP clients have no secret. The authorization server must accept them, and its `token_endpoint_auth_methods_supported` should contain `none`.
* **Scopes.** Define a scope such as `mcp:tools` and make it available to the clients that will connect. Some products add a prefix to scope names. If yours does, use the full name everywhere the examples use `mcp:tools`. If you define more than one scope, read [Scope Minimization](/docs/2026-07-28/tutorials/security/security_best_practices#scope-minimization), and list only the scopes needed for basic use in `scopes_supported`.
* **Token lifetime.** Access tokens should be short-lived, because a stolen token works until it expires. The authorization server must rotate refresh tokens for public clients.
* **Issuer in responses.** It should return `iss` in authorization responses. If it does, it must advertise `authorization_response_iss_parameter_supported`.
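Four of these points show up in the metadata document, so a short script can flag them. This is a rough sketch with the hypothetical name `review_metadata`. Audience, token format, scopes, and token lifetime still have to be checked in the product's settings or on a real token.

```python
def review_metadata(metadata: dict) -> list[str]:
    """Hypothetical helper: list the gaps that are visible in the metadata."""
    findings = []
    # Clients that follow the specification refuse to connect without this value
    if not metadata.get("code_challenge_methods_supported"):
        findings.append("code_challenge_methods_supported is missing")
    if metadata.get("client_id_metadata_document_supported") is not True:
        findings.append("CIMD support is not advertised")
    # "none" signals that clients without a secret are accepted
    if "none" not in metadata.get("token_endpoint_auth_methods_supported", []):
        findings.append("public clients are not advertised")
    if metadata.get("authorization_response_iss_parameter_supported") is not True:
        findings.append("iss in responses is not advertised")
    return findings
```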

> [!TIP]
>
> **Testing Locally**
>
> You can run an authorization server on your own machine. For example, [Keycloak](https://www.keycloak.org/securing-apps/mcp-authz-server) has experimental support for CIMD and resource indicators. To enable both, start it with `--features=cimd,resource-indicators`. You then have to create a client policy for CIMD and add your server's URL to its resource indicator allow list.

## Implementation Example

The examples below protect an MCP server that has one tool, `add`. Each server runs at `http://localhost:3000/mcp`, requires the `mcp:tools` scope, and accepts JWT access tokens signed with RS256. Before you run one, change these values:

* `ISSUER` is the exact `issuer` value from your authorization server's metadata.
* `METADATA_URL` is the URL of that metadata. If the issuer has a path, as in `https://auth.example.com/tenant1`, the RFC 8414 URL is `https://auth.example.com/.well-known/oauth-authorization-server/tenant1`, and the OpenID Connect URL is usually `https://auth.example.com/tenant1/.well-known/openid-configuration`.
* `RS256` (`RsaSha256` in C#) is the signing algorithm. Change it if your authorization server uses a different one. In Python, the published keys must then have an `alg` value.
* `mcp:tools` is the required scope.
* The expected audience is the server URL. Change it if your authorization server puts its own identifier in `aud`. It is the `audience` option in TypeScript and Python, and `ValidAudience` in C#.

In the C# example, the first two are called `issuer` and `metadataUrl`. The TypeScript and Python examples fetch the metadata at startup, so they exit if the authorization server can't be reached.
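The two URL forms for `METADATA_URL` differ in where the issuer's path goes. This sketch, with the hypothetical name `metadata_urls`, derives both from an issuer. It covers only the two forms named above and is not the full discovery order that clients follow.

```python
from urllib.parse import urlsplit


def metadata_urls(issuer: str) -> dict[str, str]:
    """Hypothetical helper: candidate values for METADATA_URL."""
    parts = urlsplit(issuer)
    origin = f"{parts.scheme}://{parts.netloc}"
    # A trailing slash is dropped when building URLs. ISSUER itself stays unchanged.
    path = parts.path.rstrip("/")
    return {
        # RFC 8414 inserts the well-known segment between the host and the path
        "rfc8414": f"{origin}/.well-known/oauth-authorization-server{path}",
        # OpenID Connect Discovery appends its segment after the path
        "oidc": f"{origin}{path}/.well-known/openid-configuration",
    }
```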

> [tab] TypeScript
>
> Install the [TypeScript SDK](https://ts.sdk.modelcontextprotocol.io/v2/) packages, a JWT library, and Zod 4:
>
> ```bash theme={null}
> npm install @modelcontextprotocol/server@^2.3.0 @modelcontextprotocol/express@^2.0.2 \
>   @modelcontextprotocol/node express jose zod@4
> npm install --save-dev tsx @types/express
> ```
>
> Set `"type": "module"` in `package.json`, and create `server.ts`:
>
> ```typescript theme={null}
> import {
>   createMcpExpressApp,
>   getOAuthProtectedResourceMetadataUrl,
>   mcpAuthMetadataRouter,
>   requireBearerAuth,
> } from "@modelcontextprotocol/express";
> import { toNodeHandler } from "@modelcontextprotocol/node";
> import {
>   createMcpHandler,
>   McpServer,
>   OAuthError,
>   OAuthErrorCode,
> } from "@modelcontextprotocol/server";
> import type { AuthInfo, OAuthMetadata } from "@modelcontextprotocol/server";
> import { createRemoteJWKSet, errors, jwtVerify } from "jose";
> import * as z from "zod";
>
> // The authorization server's issuer identifier, and where it publishes metadata
> const ISSUER = "https://auth.example.com";
> const METADATA_URL =
>   "https://auth.example.com/.well-known/oauth-authorization-server";
>
> // The URL clients connect to, which is also the audience of their tokens
> const MCP_SERVER_URL = new URL("http://localhost:3000/mcp");
>
> const metadataResponse = await fetch(METADATA_URL);
> if (!metadataResponse.ok) {
>   throw new Error(`Metadata request failed: ${metadataResponse.status}`);
> }
> const oauthMetadata = (await metadataResponse.json()) as OAuthMetadata;
> if (oauthMetadata.issuer !== ISSUER) {
>   throw new Error(`Unexpected issuer: ${oauthMetadata.issuer}`);
> }
> const jwks = createRemoteJWKSet(new URL(String(oauthMetadata.jwks_uri)));
>
> // Errors that mean the keys could not be fetched, not that the token is bad
> const JWKS_OUTAGE = [
>   "ERR_JWKS_TIMEOUT",
>   "ERR_JWKS_INVALID",
>   "ERR_JOSE_GENERIC",
> ];
>
> async function verifyAccessToken(token: string): Promise<AuthInfo> {
>   try {
>     const { payload } = await jwtVerify(token, jwks, {
>       algorithms: ["RS256"],
>       issuer: ISSUER,
>       audience: MCP_SERVER_URL.href,
>       requiredClaims: ["exp"],
>       clockTolerance: 30,
>     });
>
>     return {
>       token,
>       clientId: String(payload.client_id ?? payload.azp ?? ""),
>       scopes: typeof payload.scope === "string" ? payload.scope.split(" ") : [],
>       expiresAt: payload.exp,
>       // jwtVerify has checked that the token's audience is this server
>       resource: MCP_SERVER_URL,
>       extra: { sub: payload.sub },
>     };
>   } catch (error) {
>     // requireBearerAuth answers 401 for an OAuthError with this code, and 500
>     // for any other exception.
>     if (
>       error instanceof errors.JOSEError &&
>       !JWKS_OUTAGE.includes(error.code)
>     ) {
>       throw new OAuthError(OAuthErrorCode.InvalidToken, "Invalid access token");
>     }
>     console.error("Could not verify the token:", error);
>     throw error;
>   }
> }
>
> function createServer() {
>   const server = new McpServer({ name: "math", version: "1.0.0" });
>
>   server.registerTool(
>     "add",
>     {
>       description: "Add two numbers together",
>       inputSchema: z.object({ a: z.number(), b: z.number() }),
>     },
>     async ({ a, b }) => ({
>       content: [{ type: "text", text: String(a + b) }],
>     }),
>   );
>
>   return server;
> }
>
> const app = createMcpExpressApp();
>
> app.use(
>   mcpAuthMetadataRouter({
>     oauthMetadata,
>     resourceServerUrl: MCP_SERVER_URL,
>     scopesSupported: ["mcp:tools"],
>   }),
> );
>
> const requireAuth = requireBearerAuth({
>   verifier: { verifyAccessToken },
>   requiredScopes: ["mcp:tools"],
>   expectedResource: MCP_SERVER_URL,
>   resourceMetadataUrl: getOAuthProtectedResourceMetadataUrl(MCP_SERVER_URL),
> });
>
> const handler = toNodeHandler(createMcpHandler(createServer));
> app.all("/mcp", requireAuth, (req, res) => void handler(req, res, req.body));
>
> app.listen(3000, "127.0.0.1", (error) => {
>   if (error) throw error;
>   console.log(`MCP server listening on ${MCP_SERVER_URL}`);
> });
> ```
>
> * `mcpAuthMetadataRouter` serves the PRM document at `/.well-known/oauth-protected-resource/mcp`. It also mirrors the authorization server metadata for older clients that look for it on the MCP server.
> * `requireBearerAuth` runs your verifier on every request. It answers a missing or invalid token with a `401` challenge, and a missing scope with a `403` challenge.
> * `jwtVerify` checks the signature, issuer, audience, and lifetime. Keep its `audience` option, because `expectedResource` doesn't look at the token. `expectedResource` refuses a token if the verifier reports a different resource or none. The option requires `@modelcontextprotocol/express` 2.0.2 or later, and earlier versions ignore it.
> * `createMcpExpressApp` validates the `Host` and `Origin` headers of a server bound to localhost.
>
> Run the server:
>
> ```bash theme={null}
> npx tsx server.ts
> ```
>
> To require a scope for a single tool, see [Require authorization](https://ts.sdk.modelcontextprotocol.io/v2/serving/authorization) in the TypeScript SDK documentation.

> [tab] Python
>
> Install the [Python SDK](https://py.sdk.modelcontextprotocol.io), HTTPX2, and PyJWT with the `crypto` extra that RS256 needs:
>
> ```bash theme={null}
> pip install "mcp>=2.2" "httpx2>=2.5" "pyjwt[crypto]>=2.14"
> ```
>
> Create `server.py`:
>
> ```python theme={null}
> import asyncio
>
> import httpx2
> import jwt
>
> from mcp.server import MCPServer
> from mcp.server.auth.provider import AccessToken, TokenVerifier
> from mcp.server.auth.settings import AuthSettings
>
> # The authorization server's issuer identifier, and where it publishes metadata
> ISSUER = "https://auth.example.com"
> METADATA_URL = "https://auth.example.com/.well-known/oauth-authorization-server"
>
> # The URL clients connect to, which is also the audience of their tokens
> MCP_SERVER_URL = "http://localhost:3000/mcp"
>
>
> class JWTTokenVerifier(TokenVerifier):
>     def __init__(self) -> None:
>         metadata = httpx2.get(METADATA_URL).raise_for_status().json()
>         if metadata["issuer"] != ISSUER:
>             raise RuntimeError(f"Unexpected issuer: {metadata['issuer']}")
>         self.jwks_client = jwt.PyJWKClient(metadata["jwks_uri"], timeout=5)
>
>     async def verify_token(self, token: str) -> AccessToken | None:
>         try:
>             # PyJWKClient blocks while it fetches keys, so keep it off the event loop
>             signing_key = await asyncio.to_thread(
>                 self.jwks_client.get_signing_key_from_jwt, token
>             )
>             claims = jwt.decode(
>                 token,
>                 signing_key,
>                 algorithms=["RS256"],
>                 issuer=ISSUER,
>                 audience=MCP_SERVER_URL,
>                 leeway=30,
>                 options={"require": ["exp"]},
>             )
>         except jwt.PyJWKClientConnectionError:
>             # An unreachable JWKS endpoint is an outage, not an invalid token
>             raise
>         except jwt.PyJWTError:
>             return None
>
>         scope = claims.get("scope")
>
>         return AccessToken(
>             token=token,
>             client_id=claims.get("client_id") or claims.get("azp") or "",
>             scopes=scope.split() if isinstance(scope, str) else [],
>             expires_at=int(claims["exp"]),
>             # jwt.decode has checked that the token's audience is this server
>             resource=MCP_SERVER_URL,
>             subject=claims.get("sub"),
>             claims=claims,
>         )
>
>
> mcp = MCPServer(
>     "Math",
>     token_verifier=JWTTokenVerifier(),
>     # model_validate keeps ISSUER as it is. AnyHttpUrl(ISSUER) would add a trailing
>     # slash, and the issuer is compared character by character.
>     auth=AuthSettings.model_validate(
>         {
>             "issuer_url": ISSUER,
>             "resource_server_url": MCP_SERVER_URL,
>             "required_scopes": ["mcp:tools"],
>             "validate_token_resource": True,
>         }
>     ),
> )
>
>
> @mcp.tool()
> def add(a: float, b: float) -> float:
>     """Add two numbers together."""
>     return a + b
>
>
> if __name__ == "__main__":
>     mcp.run(transport="streamable-http", port=3000)
> ```
>
> * The SDK serves the PRM document at `/.well-known/oauth-protected-resource/mcp` and builds it from `AuthSettings`.
> * Returning `None` from `verify_token` produces a `401` challenge. A token without one of `required_scopes` gets a `403` challenge.
> * `jwt.decode` checks the signature, issuer, audience, and lifetime. Keep its `audience` argument, because `validate_token_resource` doesn't look at the token. `validate_token_resource` makes the SDK refuse a token if `AccessToken.resource` isn't `resource_server_url`. The setting requires SDK version 2.2 or later, and earlier versions ignore it.
> * The SDK doesn't put `scope` in its challenges. After a `401`, clients find the scopes in `scopes_supported` instead. After a `403`, some clients request only the scopes they already have, so step-up authorization might not get the missing scope.
>
> Run the server:
>
> ```bash theme={null}
> python server.py
> ```
>
> For more details, see [Authorization](https://py.sdk.modelcontextprotocol.io/run/authorization/) in the Python SDK documentation.

> [tab] C#
>
> This example uses the [C# SDK](https://csharp.sdk.modelcontextprotocol.io) and ASP.NET Core's JWT bearer authentication on .NET 10. Create `ProtectedMcpServer.csproj`:
>
> ```xml theme={null}
> <Project Sdk="Microsoft.NET.Sdk.Web">
>
>   <PropertyGroup>
>     <TargetFramework>net10.0</TargetFramework>
>     <Nullable>enable</Nullable>
>     <ImplicitUsings>enable</ImplicitUsings>
>   </PropertyGroup>
>
>   <ItemGroup>
>     <PackageReference Include="Microsoft.AspNetCore.Authentication.JwtBearer" Version="10.0.14" />
>     <PackageReference Include="ModelContextProtocol.AspNetCore" Version="2.4.0" />
>   </ItemGroup>
>
> </Project>
> ```
>
> Create `Program.cs`:
>
> ```csharp theme={null}
> using System.ComponentModel;
> using Microsoft.AspNetCore.Authentication.JwtBearer;
> using Microsoft.IdentityModel.Tokens;
> using ModelContextProtocol.Server;
>
> // The authorization server's issuer identifier, and where it publishes metadata
> var issuer = "https://auth.example.com";
> var metadataUrl = "https://auth.example.com/.well-known/oauth-authorization-server";
>
> // The URL clients connect to, which is also the audience of their tokens
> var mcpServerUrl = "http://localhost:3000/mcp";
>
> var serverOrigin = new Uri(mcpServerUrl).GetLeftPart(UriPartial.Authority);
> var mcpPath = new Uri(mcpServerUrl).AbsolutePath.TrimEnd('/');
> var resourceMetadataUrl = $"{serverOrigin}/.well-known/oauth-protected-resource{mcpPath}";
>
> // Browser origins and host names that the server doesn't reject
> string[] allowedOrigins = [serverOrigin];
> var allowedHosts = "localhost;127.0.0.1;[::1]";
>
> var builder = WebApplication.CreateBuilder(args);
> builder.Configuration["AllowedHosts"] = allowedHosts;
>
> builder.Services.AddAuthentication(JwtBearerDefaults.AuthenticationScheme)
> .AddJwtBearer(options =>
> {
>     options.MetadataAddress = metadataUrl;
>     options.BackchannelTimeout = TimeSpan.FromSeconds(5);
>     options.RefreshInterval = TimeSpan.FromSeconds(30);
>     options.MapInboundClaims = false;
>     options.TokenValidationParameters = new TokenValidationParameters
>     {
>         // ValidIssuer alone would also accept the issuer named in the metadata
>         IssuerValidatorUsingConfiguration = (tokenIssuer, _, _, configuration) =>
>             tokenIssuer == issuer && configuration?.Issuer == issuer
>                 ? tokenIssuer
>                 : throw new SecurityTokenInvalidIssuerException("Unexpected issuer"),
>         ValidAudience = mcpServerUrl,
>         IgnoreTrailingSlashWhenValidatingAudience = false,
>         ClockSkew = TimeSpan.FromSeconds(30),
>         NameClaimType = "sub",
>         ValidAlgorithms = [SecurityAlgorithms.RsaSha256],
>     };
>     options.Events = new JwtBearerEvents
>     {
>         // Point clients to the PRM document and name the scope they need
>         OnChallenge = context =>
>         {
>             context.HandleResponse();
>             var error = context.AuthenticateFailure is null ? "" : "error=\"invalid_token\", ";
>             context.Response.StatusCode = StatusCodes.Status401Unauthorized;
>             context.Response.Headers.WWWAuthenticate =
>                 $"Bearer {error}scope=\"mcp:tools\", resource_metadata=\"{resourceMetadataUrl}\"";
>             return Task.CompletedTask;
>         },
>         // If the signing keys were never downloaded, this throws and the client gets a 500
>         OnAuthenticationFailed = context => context.Options.ConfigurationManager!
>             .GetConfigurationAsync(context.HttpContext.RequestAborted),
>         // Tell clients which scope they need when a valid token lacks it
>         OnForbidden = context =>
>         {
>             context.Response.Headers.WWWAuthenticate =
>                 $"Bearer error=\"insufficient_scope\", scope=\"mcp:tools\", resource_metadata=\"{resourceMetadataUrl}\"";
>             return Task.CompletedTask;
>         },
>     };
> })
> .AddMcp(options =>
> {
>     options.ResourceMetadata = new()
>     {
>         Resource = mcpServerUrl,
>         AuthorizationServers = { issuer },
>         ScopesSupported = ["mcp:tools"],
>     };
> });
>
> builder.Services.AddAuthorizationBuilder()
>     .AddPolicy("mcp:tools", policy => policy
>         .RequireAuthenticatedUser()
>         .RequireAssertion(context => context.User.FindAll("scope")
>             .SelectMany(claim => claim.Value.Split(' '))
>             .Contains("mcp:tools")));
>
> builder.Services.AddMcpServer()
>     .WithHttpTransport()
>     .WithTools<MathTools>();
>
> var app = builder.Build();
>
> // Reject browser requests from other origins, which protects against DNS rebinding
> app.Use(async (context, next) =>
> {
>     var origin = context.Request.Headers.Origin.ToString();
>     if (origin.Length > 0 && context.Request.Path.StartsWithSegments(mcpPath)
>         && !allowedOrigins.Contains(origin))
>     {
>         context.Response.StatusCode = StatusCodes.Status403Forbidden;
>         return;
>     }
>     await next();
> });
>
> app.UseAuthentication();
> app.UseAuthorization();
>
> app.MapMcp(mcpPath).RequireAuthorization("mcp:tools");
>
> app.Run("http://localhost:3000");
>
> [McpServerToolType]
> public sealed class MathTools
> {
>     [McpServerTool, Description("Add two numbers together.")]
>     public static double Add(double a, double b) => a + b;
> }
> ```
>
> * `AddMcp` serves the PRM document at `/.well-known/oauth-protected-resource/mcp`.
> * `AddJwtBearer` downloads the signing keys and validates the signature, issuer, audience, and lifetime. By default it accepts tokens for five minutes after they expire, so the example sets `ClockSkew`. The example sets `MetadataAddress` because the `Authority` option only looks for OpenID Connect Discovery metadata.
> * The `mcp:tools` policy enforces the scope. `RequireAuthorization()` on its own accepts any valid token.
> * `OnChallenge` and `OnForbidden` write the `401` and `403` challenges. The SDK's own `401` challenge has no `scope`, and behind a proxy its `resource_metadata` URL can be wrong. The SDK sends no `403` challenge at all.
> * JWT bearer authentication only downloads metadata over HTTPS. With any other URL, requests fail with a `500`. If your local authorization server uses plain HTTP, set `options.RequireHttpsMetadata = false` in `AddJwtBearer`. Do this only in development.
> * `OnAuthenticationFailed` makes the server answer `500` if it has never been able to download the signing keys. Without it, ASP.NET Core answers `401`.
> * ASP.NET Core downloads the signing keys again every 12 hours, or when it sees an unknown key. It answers `401` for an unknown key until the download is done. By default, unknown keys trigger at most one download every five minutes, so a new key can be refused for that long. The example sets `RefreshInterval` to shorten this interval.
> * The [transport specification](/specification/2026-07-28/basic/transports/streamable-http) requires servers to validate the `Origin` header. The SDK doesn't do this, so the example does it in middleware.
>
> Run the server:
>
> ```bash theme={null}
> dotnet run
> ```
>
> For per-tool authorization with `[Authorize]`, see [Identity and Role Propagation](https://csharp.sdk.modelcontextprotocol.io/concepts/identity/identity.html) in the C# SDK documentation. A failed `[Authorize]` check on a tool returns a JSON-RPC error and no `403` challenge, so clients can't start step-up authorization from it.

### Opaque Tokens

If your authorization server issues opaque tokens, use its SDK or validation API if it has one. If it supports [token introspection](https://datatracker.ietf.org/doc/html/rfc7662), its metadata lists the endpoint as `introspection_endpoint`.

> [!NOTE]
>
> To call the introspection endpoint, your MCP server needs its own credentials
> at the authorization server, with permission to introspect tokens issued for
> it. Without that permission, the authorization server might report valid
> tokens as inactive instead of returning an error.

With introspection, reject the token unless the response meets all of these:

| Field | Requirement |
| - | - |
| `active` | Must be `true`. |
| `aud` | Must be present and contain the expected audience, usually your server's URL. |
| `exp` | Must be in the future. |

Don't reject a token for a missing scope. Pass its `scope` values to the SDK, which answers a missing scope with a `403` challenge so that the client can request it. Rejecting the token produces a `401` instead.

> [!NOTE]
>
> RFC 7662 makes `aud`, `scope`, and `exp` optional. Check that your
> authorization server returns them, and enable any that it omits. Reject a
> token whose response lacks `aud` or `exp`.
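
The sketch below applies the table's checks to a parsed introspection response. It is independent of any SDK. `check_introspection` and `InvalidToken` are hypothetical names, and it assumes your server turns `InvalidToken` into a `401`.

```python
import time
from typing import Optional


class InvalidToken(Exception):
    """Hypothetical error that the server maps to a 401."""


def check_introspection(
    result: dict, audience: str, now: Optional[float] = None
) -> list[str]:
    """Return the token's scopes, or raise InvalidToken."""
    now = time.time() if now is None else now

    if result.get("active") is not True:
        raise InvalidToken("token is not active")

    # aud can be a single string or a list of strings
    aud = result.get("aud")
    audiences = [aud] if isinstance(aud, str) else aud
    if not isinstance(audiences, list) or audience not in audiences:
        raise InvalidToken("missing or unexpected audience")

    exp = result.get("exp")
    if not isinstance(exp, (int, float)) or exp <= now:
        raise InvalidToken("missing or past expiry")

    # A missing scope is not an error here: the SDK answers it with a 403
    return result.get("scope", "").split()
```

Wrapping a string `aud` in a list keeps the comparison exact. Using `in` directly on a string would match substrings.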

If the introspection endpoint can't be reached or returns an error, answer the client with a `5xx`, because a `401` makes the client sign the user in again. Do the same when the introspection endpoint itself returns a `401`: that means the authorization server rejected your MCP server's credentials, not the user's token.
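
A minimal sketch of the call, assuming the authorization server accepts your server's credentials through HTTP Basic authentication. `introspect` and `IntrospectionUnavailable` are hypothetical names, and the five-second timeout is an arbitrary choice.

```python
import base64
import http.client
import json
import urllib.parse
import urllib.request


class IntrospectionUnavailable(Exception):
    """Hypothetical error that the server maps to a 5xx."""


def introspect(
    token: str,
    endpoint: str,
    client_id: str,
    client_secret: str,
    urlopen=urllib.request.urlopen,  # Replaceable in tests
) -> dict:
    # Assumption: HTTP Basic client authentication, with form-encoded credentials
    user = urllib.parse.quote_plus(client_id)
    password = urllib.parse.quote_plus(client_secret)
    credentials = base64.b64encode(f"{user}:{password}".encode()).decode()

    request = urllib.request.Request(
        endpoint,
        data=urllib.parse.urlencode({"token": token}).encode(),
        headers={
            "Authorization": f"Basic {credentials}",
            "Content-Type": "application/x-www-form-urlencoded",
            "Accept": "application/json",
        },
        method="POST",
    )
    try:
        with urlopen(request, timeout=5) as response:
            result = json.load(response)
    except (OSError, http.client.HTTPException, ValueError) as error:
        # Covers network failures, HTTP error statuses (401 included), and bad JSON
        raise IntrospectionUnavailable("introspection failed") from error

    if not isinstance(result, dict):
        raise IntrospectionUnavailable("unexpected introspection response")
    return result
```

An inactive token comes back as a normal result with `active` set to `false`, so only real failures raise. This call blocks, so an async server should run it in a thread or use an async HTTP client.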

If you cache tokens or introspection results, encrypt the tokens and delete each entry no later than its token's expiry.
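
One possible in-memory cache is sketched below. It swaps encryption for a SHA-256 hash as the lookup key, so the token itself is never stored. `IntrospectionCache` is a hypothetical name, and the 60-second `max_age` is an assumption.

```python
import hashlib
import time
from typing import Callable, Optional


class IntrospectionCache:
    """Hypothetical cache of validated introspection results."""

    def __init__(self, max_age: float = 60, clock: Callable[[], float] = time.time):
        self._max_age = max_age  # Assumption: 60 seconds of staleness is acceptable
        self._clock = clock
        self._entries: dict[str, tuple[float, dict]] = {}

    @staticmethod
    def _key(token: str) -> str:
        # Store a hash of the token instead of the token
        return hashlib.sha256(token.encode()).hexdigest()

    def put(self, token: str, result: dict) -> None:
        # The entry expires with the token, or after max_age if that is sooner
        expires = min(result["exp"], self._clock() + self._max_age)
        self._entries[self._key(token)] = (expires, result)

    def get(self, token: str) -> Optional[dict]:
        self.purge()
        entry = self._entries.get(self._key(token))
        return entry[1] if entry else None

    def purge(self) -> None:
        """Delete every expired entry."""
        now = self._clock()
        self._entries = {k: v for k, v in self._entries.items() if v[0] > now}
```

`max_age` limits how long a revoked token keeps working. Entries are only deleted when `purge` runs, so also call it on a timer if the server can sit idle.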

With the TypeScript and Python SDKs, validate the token in your verifier. With `expectedResource` (TypeScript) or `validate_token_resource` (Python) set, as in the examples above, the SDK compares the `resource` value your verifier returns with your server's URL. The SDK doesn't check the token's audience, so check `aud` yourself before you return `resource`.

If introspection fails, throw from the verifier so that the client gets a `5xx`. In TypeScript, throw an error that isn't an `OAuthError`. In Python, raise an exception instead of returning `None`.

For MCP servers written in C#, use your authorization server's ASP.NET Core library in place of `AddJwtBearer`, if one exists. Otherwise, if the authorization server supports introspection, use `AddOAuth2Introspection` from the [`Duende.AspNetCore.Authentication.OAuth2Introspection`](https://www.nuget.org/packages/Duende.AspNetCore.Authentication.OAuth2Introspection) package. With this handler:

* Check `aud` in the `OnTokenValidated` event. The handler doesn't validate it.
* In `OnAuthenticationFailed`, check `context.Error` and throw unless the token is inactive, so the client gets a `500`. Otherwise the handler answers an introspection failure with a `401`, as it does for an inactive token.
* Write the `401` and `403` challenges elsewhere, such as in an `IAuthorizationMiddlewareResultHandler`. The handler has no `OnChallenge` or `OnForbidden` event, and its `401` has no `WWW-Authenticate` header.

### Deploying Beyond Localhost

Change the server URL to the exact `https` URL that clients connect to. The examples use it as the PRM `resource` and as the expected audience. If its path isn't `/mcp`, change the route too: the `app.all` path in TypeScript and the `streamable_http_path` argument of `mcp.run` in Python. The C# example takes the route from the URL. In TypeScript, `new URL()` adds a trailing slash to a URL that has no path, and the token's `aud` then has to include the slash.
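
The sketch below shows which values follow from that one URL, including the PRM location that RFC 9728 forms by inserting the well-known prefix between the host and the path. `deployment_values` and `mcp.example.com` are hypothetical, and the URL is assumed to have no query string.

```python
from urllib.parse import urlsplit


def deployment_values(server_url: str) -> dict[str, str]:
    """Hypothetical helper: derive settings from the public server URL."""
    parts = urlsplit(server_url)  # Assumption: no query string
    if parts.scheme != "https":
        raise ValueError("clients must reach the server over HTTPS")

    # A lone trailing slash after the host adds nothing to the well-known URL
    suffix = "" if parts.path in ("", "/") else parts.path
    return {
        "resource": server_url,  # Used unchanged
        "audience": server_url,  # Compared exactly with the token's aud
        "route": parts.path or "/",
        "prm_url": f"https://{parts.netloc}/.well-known/oauth-protected-resource{suffix}",
    }


print(deployment_values("https://mcp.example.com/api/mcp")["prm_url"])
# https://mcp.example.com/.well-known/oauth-protected-resource/api/mcp
```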

Clients must reach your server over HTTPS. The examples serve plain HTTP, so put them behind a reverse proxy or load balancer that terminates TLS and keeps the original `Host` header. If the proxy runs on the same machine as your server, keep listening on localhost and change only the accepted hosts and origins.

The examples listen only on localhost and reject requests with any other `Host` header. Configure the hosts and browser origins you accept:

* **TypeScript**: Pass `host`, `allowedHosts`, and `allowedOrigins` to `createMcpExpressApp`, and change the address given to `app.listen`. Both lists take host names without a scheme or port. If no browser client connects, pass an empty `allowedOrigins` list, because the SDK doesn't check `Origin` without it. Set `NODE_ENV=production` so that Express doesn't send stack traces to clients.
* **Python**: Pass `host` and a `TransportSecuritySettings` object as `transport_security` to `mcp.run`. Import the class from `mcp.server.transport_security`, and set its `allowed_hosts` and `allowed_origins`. The SDK checks neither header if you change `host` and leave this out. A host must match the `Host` header exactly, including the port if it has one, and an origin must include its scheme. End an entry with `:*` to accept any port.
* **C#**: Change the URL given to `app.Run` to the address to listen on, such as `http://0.0.0.0:3000`. Change `allowedOrigins`, whose entries include the scheme, and `allowedHosts`, whose entries have no scheme or port.
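
The Python matching rules are easy to get wrong, so the sketch below models them as described above. It is an illustration and not the SDK's code. `matches` and the `example.com` values are hypothetical.

```python
def matches(value: str, allowed: list[str]) -> bool:
    """Hypothetical model of the rules: exact match, or any port with ':*'."""
    for entry in allowed:
        if entry.endswith(":*"):
            base, _, port = value.rpartition(":")
            if base == entry[:-2] and port.isdigit():
                return True
        elif value == entry:
            return True
    return False


print(matches("mcp.example.com:8443", ["mcp.example.com"]))  # False: port differs
print(matches("mcp.example.com:8443", ["mcp.example.com:*"]))  # True
print(matches("https://app.example.com", ["app.example.com"]))  # False: no scheme
```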

Accepting an origin doesn't enable CORS. Clients that run in a browser also need CORS middleware that answers preflight requests before authentication and exposes the `WWW-Authenticate` header.
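
A minimal ASGI sketch of those two duties, assuming it wraps the app outside the authentication layer. `Cors`, the origin, and the allowed methods are assumptions. In production, prefer your framework's own CORS middleware.

```python
ALLOWED_ORIGINS = {b"https://app.example.com"}  # Assumption: your browser client


class Cors:
    """Hypothetical ASGI middleware that runs before authentication."""

    def __init__(self, app):
        self.app = app

    async def __call__(self, scope, receive, send):
        headers = dict(scope["headers"]) if scope["type"] == "http" else {}
        origin = headers.get(b"origin")
        if origin not in ALLOWED_ORIGINS:
            # Add no CORS headers and let the app's Origin check decide
            await self.app(scope, receive, send)
            return

        cors = [(b"access-control-allow-origin", origin), (b"vary", b"Origin")]

        if scope["method"] == "OPTIONS" and b"access-control-request-method" in headers:
            # Preflight requests carry no token, so answer them here
            requested = headers.get(b"access-control-request-headers", b"")
            cors.append((b"access-control-allow-methods", b"GET, POST"))  # Assumption
            cors.append((b"access-control-allow-headers", requested))
            await send({"type": "http.response.start", "status": 204, "headers": cors})
            await send({"type": "http.response.body", "body": b""})
            return

        # Let browser code read the challenge on 401 and 403 responses
        cors.append((b"access-control-expose-headers", b"WWW-Authenticate"))

        async def send_with_cors(message):
            if message["type"] == "http.response.start":
                message = {**message, "headers": [*message.get("headers", []), *cors]}
            await send(message)

        await self.app(scope, receive, send_with_cors)
```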

This protocol revision has no sessions, so ignore the `Mcp-Session-Id` header if your server supports only this revision. If it also accepts older clients, never use a session ID as proof of who the caller is. See [Session Hijacking](/docs/2025-11-25/tutorials/security/security_best_practices#session-hijacking) in the 2025-11-25 documentation.

## Testing the Server

First check discovery. These requests don't need a token:

```bash theme={null}
curl -i -X POST http://localhost:3000/mcp
curl http://localhost:3000/.well-known/oauth-protected-resource/mcp
```

The first command should print a `401` with a `WWW-Authenticate` header. The second should print the PRM document, which contains your server's URL and your issuer.

Also open your `METADATA_URL` and check that it contains `code_challenge_methods_supported`, which tells clients that the authorization server supports PKCE. Some clients work without this field, but others refuse to connect.
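
These discovery checks can be scripted roughly as follows. `fetch_json` and `discovery_problems` are hypothetical helpers. Looking for `S256` specifically is an assumption that goes slightly beyond checking that the field exists.

```python
import json
import urllib.request


def fetch_json(url: str) -> dict:
    """Hypothetical helper: download and parse a metadata document."""
    with urllib.request.urlopen(url, timeout=5) as response:
        return json.load(response)


def discovery_problems(prm: dict, metadata: dict, server_url: str) -> list[str]:
    """Hypothetical helper: compare the PRM and authorization server metadata."""
    problems = []
    if prm.get("resource") != server_url:
        problems.append("PRM resource is not the server URL")
    if metadata.get("issuer") not in prm.get("authorization_servers", []):
        problems.append("issuer is not listed in the PRM document")
    # Assumption: clients use the S256 challenge method
    if "S256" not in metadata.get("code_challenge_methods_supported", []):
        problems.append("S256 is not in code_challenge_methods_supported")
    return problems
```

Pass it `fetch_json` results for the PRM URL and your `METADATA_URL`, along with `http://localhost:3000/mcp`. An empty list means these three checks passed.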

Then run the full flow with the [MCP Inspector](/docs/2026-07-28/tools/inspector/authorization), which needs Node.js 22.23.4+, 24.22.1+, or 26.12.1+. The command below runs the login flow and calls the tool:

```bash theme={null}
npx @modelcontextprotocol/inspector --cli http://localhost:3000/mcp --transport http \
  --protocol-era modern \
  --client-metadata-url https://app.example.com/oauth/client-metadata.json \
  --method tools/call --tool-name add --tool-arg a=2 b=3
```

`--protocol-era modern` makes the Inspector use the 2026-07-28 protocol.

By default, the Inspector's redirect URI is `http://127.0.0.1:6276/oauth/callback` (change it with `--callback-url`; it must be a loopback address). `--client-metadata-url` is the URL of a metadata document that you host, with this redirect URI in its `redirect_uris`. The authorization server must be able to fetch it. For a pre-registered client, register the redirect URI and use `--client-id` instead, with `--client-secret` if the client has a secret.
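
As a rough starting point, the script below prints a metadata document for the URL in the command above. The `client_name` and the last three fields are assumptions for a public client that uses the authorization code flow.

```python
import json

# Must be identical to the URL where you host the document
CLIENT_METADATA_URL = "https://app.example.com/oauth/client-metadata.json"

document = {
    "client_id": CLIENT_METADATA_URL,
    "client_name": "Inspector test client",  # Hypothetical display name
    "redirect_uris": ["http://127.0.0.1:6276/oauth/callback"],  # Inspector default
    # Assumptions: a public client with no secret, using the code flow
    "grant_types": ["authorization_code"],
    "response_types": ["code"],
    "token_endpoint_auth_method": "none",
}

print(json.dumps(document, indent=2))
```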

You can also connect from a client such as [Visual Studio Code](https://code.visualstudio.com). Run **MCP: Add Server** from the Command Palette, choose HTTP, and enter `http://localhost:3000/mcp`.

> [!NOTE]
>
> **Common Issues**
>
> * **The authorization server rejects the client ID.** It must be able to fetch the `client_id` URL from its own network. If it has a list of trusted client domains, the list must include the URL's host.
> * **The metadata document is invalid.** Its `client_id` must be identical to its URL, including any trailing slash. The redirect URI in the request must be in `redirect_uris`. Authorization servers should accept any port for a loopback IP address, but some compare the port too.
> * **The authorization server rejects the `resource` value.** Register your server's URL exactly as clients send it, including the path and any trailing slash. The error might be `invalid_target`.
> * **The Inspector prints `auth_required` after a successful login.** Your server refused the new token. The command prints the same message for a `401` and a `403`. To see which one it is, send the token with `curl -i -X POST http://localhost:3000/mcp -H "Content-Type: application/json" -H "Authorization: Bearer <token>"`.
> * **The Inspector still fails after you fix the configuration.** It keeps tokens and client details between runs. Add `--relogin` to discard them.
> * **Every token gets a `401`.** Decode a test token. `iss` must be exactly the same as `ISSUER`, and `aud` must contain exactly the expected audience, `http://localhost:3000/mcp` in the examples. If the token isn't a JWT, see [Opaque Tokens](#opaque-tokens). Also check that the clocks of your MCP server and the authorization server agree.
> * **Every token gets a `403`.** If the response has an `insufficient_scope` error, the token's `scope` claim doesn't contain `mcp:tools`. Some authorization servers use a claim such as `scp`, or an array instead of a string. In that case, change the code that reads the claim. If the token uses a shorter scope name than the one clients request, convert it to the full name in the same code. If the response has no such error, the `Host` or `Origin` header might have been refused. For a refused `Host`, the Python SDK answers `421` and ASP.NET Core answers `400`.
> * **The client refuses to start the flow.** Check that the authorization server metadata has `code_challenge_methods_supported` and that its `issuer` matches the PRM document.
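
For the `401` and `403` cases, a small debugging script can decode a test token locally. This sketch skips the signature check, so use it only to inspect tokens and never to accept them. The function names are hypothetical.

```python
import base64
import json


def peek_claims(token: str) -> dict:
    """Hypothetical debugging helper. It does NOT verify the signature."""
    parts = token.split(".")
    if len(parts) != 3:
        raise ValueError("not a signed JWT, so it might be an opaque token")
    # JWT segments drop base64 padding, so restore it before decoding
    payload = parts[1] + "=" * (-len(parts[1]) % 4)
    return json.loads(base64.urlsafe_b64decode(payload))


def read_scopes(claims: dict) -> list[str]:
    """Accept scope or scp, as a space-separated string or an array."""
    value = claims.get("scope", claims.get("scp", []))
    return value.split() if isinstance(value, str) else list(value)


def diagnose(token: str, issuer: str, audience: str) -> list[str]:
    claims = peek_claims(token)
    aud = claims.get("aud", [])
    audiences = [aud] if isinstance(aud, str) else aud

    problems = []
    if claims.get("iss") != issuer:
        problems.append(f"401: iss is {claims.get('iss')!r}")
    if audience not in audiences:
        problems.append(f"401: aud is {aud!r}")
    if "mcp:tools" not in read_scopes(claims):
        problems.append("403: mcp:tools is missing")
    return problems
```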

## Common Pitfalls and How to Avoid Them

Read [Security Best Practices](/docs/2026-07-28/tutorials/security/security_best_practices) for attacks and how to prevent them, and [Security Considerations](/specification/2026-07-28/basic/authorization/security-considerations) for the requirements in the specification. These topics matter most in the following cases:

* **Your server calls other APIs**: It must get a separate token for each of them. See [Token Passthrough](/docs/2026-07-28/tutorials/security/security_best_practices#token-passthrough).
* **Your server proxies OAuth with one static client ID**: It must get the user's consent for each MCP client. See [Confused Deputy Problem](/docs/2026-07-28/tutorials/security/security_best_practices#confused-deputy-problem).
* **Your tools return state handles**: See [State Handle Hijacking](/docs/2026-07-28/tutorials/security/security_best_practices#state-handle-hijacking).
* **You build a client**: See [Mix-Up Attacks](/docs/2026-07-28/tutorials/security/security_best_practices#mix-up-attacks), [OAuth Authorization URL Validation](/docs/2026-07-28/tutorials/security/security_best_practices#oauth-authorization-url-validation), and [Server-Side Request Forgery](/docs/2026-07-28/tutorials/security/security_best_practices#server-side-request-forgery-ssrf).

The list below covers other common mistakes in a protected server and its authorization server:

* **Don't write your own token validation**. Use well-tested libraries for signature checks, claims validation, and authorization decisions.
* **Always validate the audience**. A correctly signed token from your authorization server might be meant for another service. Compare the audience exactly with your server's URL, or with the identifier your authorization server uses for this server only. Don't accept a value that several servers share, such as `api`.
* **Accept only access tokens**. Never accept an ID token. If your authorization server follows [RFC 9068](https://datatracker.ietf.org/doc/html/rfc9068), check that the token's `typ` header is `at+jwt` or `application/at+jwt`. The examples don't check it, because many authorization servers use another value.
* **Accept only one issuer**. Reject tokens from other issuers or tenants, unless your server is meant to be multi-tenant.
* **Return complete challenges**. Where your SDK allows it, include `resource_metadata` and `scope` in `401` and `403` challenges. List every scope the operation needs at once. Leave `offline_access` out of challenges and `scopes_supported`, because your server doesn't need refresh tokens.
* **Return `5xx` during an outage**. If your server can't reach the JWKS or introspection endpoint, return a `5xx` status, as the TypeScript and Python examples do. The C# example does this only until it has downloaded the keys once. A `401` makes users log in again, and that doesn't fix the problem.
* **Separate client and server credentials**. Don't use your MCP server's introspection credentials in end-user flows.
* **Don't log credentials**. Remove `Authorization` headers, tokens, authorization codes, and secrets from your logs. Return generic errors to clients and keep the details in your own logs.
* **Restrict Dynamic Client Registration**. If your authorization server supports [DCR](#client-registration-approaches) with an open `registration_endpoint`, anyone can register a client. Disable DCR if your clients don't depend on it. Otherwise, restrict registration with controls such as trusted hosts and rate limits.
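
Two of these items, complete challenges and clean logs, can be sketched in a few lines. `bearer_challenge` and `RedactBearer` are hypothetical names. The filter assumes tokens appear in logs after the word `Bearer`, so it misses authorization codes, secrets, and tracebacks.

```python
import logging
import re


def bearer_challenge(
    resource_metadata: str, scopes: list[str], insufficient_scope: bool = False
) -> str:
    """Hypothetical helper: build a WWW-Authenticate value for a 401 or 403."""
    # List every needed scope at once and leave out offline_access
    wanted = " ".join(s for s in scopes if s != "offline_access")
    params = [f'scope="{wanted}"', f'resource_metadata="{resource_metadata}"']
    if insufficient_scope:  # The 403 case
        params.insert(0, 'error="insufficient_scope"')
    return "Bearer " + ", ".join(params)


class RedactBearer(logging.Filter):
    """Hypothetical filter that hides bearer tokens in log messages."""

    # Assumption: tokens follow the word Bearer and use RFC 6750 token characters
    PATTERN = re.compile(r"Bearer\s+[A-Za-z0-9\-._~+/]+=*", re.IGNORECASE)

    def filter(self, record: logging.LogRecord) -> bool:
        record.msg = self.PATTERN.sub("Bearer [redacted]", record.getMessage())
        record.args = None  # The message is already formatted
        return True


handler = logging.StreamHandler()
handler.addFilter(RedactBearer())
logging.getLogger().addHandler(handler)
```

The filter goes on the handler because a filter on a logger doesn't see records that propagate from child loggers.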

## Related Standards and Documentation

MCP authorization builds on these specifications:

* **[OAuth 2.1](https://datatracker.ietf.org/doc/html/draft-ietf-oauth-v2-1-13)**: The core authorization framework
* **[RFC 9728](https://datatracker.ietf.org/doc/html/rfc9728)**: Protected Resource Metadata
* **[RFC 8414](https://datatracker.ietf.org/doc/html/rfc8414)**: Authorization Server Metadata
* **[OpenID Connect Discovery 1.0](https://openid.net/specs/openid-connect-discovery-1_0.html)**: The alternative to RFC 8414
* **[RFC 8707](https://datatracker.ietf.org/doc/html/rfc8707)**: Resource Indicators
* **[RFC 9207](https://datatracker.ietf.org/doc/html/rfc9207)**: Authorization Server Issuer Identification
* **[OAuth Client ID Metadata Document](https://datatracker.ietf.org/doc/html/draft-ietf-oauth-client-id-metadata-document-00)**: Client IDs that are URLs
* **[RFC 6750](https://datatracker.ietf.org/doc/html/rfc6750)**: Bearer Token Usage

For more details, see:

* [Authorization Specification](/specification/2026-07-28/basic/authorization)
* [Security Best Practices](/docs/2026-07-28/tutorials/security/security_best_practices)
* [Authorization Extensions](/extensions/auth/overview), for machine-to-machine and enterprise-managed authorization
* [Available MCP SDKs](/docs/2026-07-28/sdk)